# Launch demos

Demos shown at model launches, each with the exact prompt and setup so you can reproduce it. Entries are organised as `launch-demos/<model>/<demo-name>/`.
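
Because the layout is two levels deep, the entries can be listed from directory names alone. A minimal sketch, assuming every directory at that depth is a demo and that you run it from the repository root; `list_demos` is a hypothetical helper, not part of this repo.

```python
from pathlib import Path


def list_demos(root: Path) -> list[tuple[str, str]]:
    """Hypothetical helper: return sorted (model, demo-name) pairs under root."""
    # Assumption: every directory matching <model>/<demo-name> is a demo.
    return sorted(
        (path.parent.name, path.name)
        for path in root.glob("*/*")
        if path.is_dir()  # skip loose files inside a model directory
    )


if __name__ == "__main__":
    # Assumption: the working directory is the repository root.
    for model, demo in list_demos(Path("launch-demos")):
        print(f"{model}/{demo}")
```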

Entries are added on or after launch day and only ever reference publicly available models. Each follows [`_template/README.md`](../_template/README.md) and links to a transcript where one can be shared.
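
One way to start an entry is to copy the template into a new demo directory and fill it in. A minimal sketch, assuming each entry keeps its write-up in a file named `README.md`; `new_entry` and its parameters are hypothetical, not tooling this repo provides.

```python
from pathlib import Path


def new_entry(repo: Path, model: str, demo: str) -> Path:
    """Hypothetical helper: copy the template into launch-demos/<model>/<demo>/."""
    # Read first, so a missing template fails before any directory is created.
    template = (repo / "_template" / "README.md").read_bytes()

    entry = repo / "launch-demos" / model / demo
    # Raises FileExistsError if the entry exists, so nothing is overwritten.
    entry.mkdir(parents=True)

    # Assumption: the entry's write-up is also named README.md.
    readme = entry / "README.md"
    readme.write_bytes(template)
    return readme
```

From the repository root, `new_entry(Path("."), "example-model", "example-demo")` (placeholder names) would create `launch-demos/example-model/example-demo/README.md`. The copy is byte for byte, so any relative links in the template may need adjusting for the deeper path.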
